---
name: cold-start-interview
description: >
  Practice-profile interview that recommends and installs a starter pack of
  community legal skills. This IS the cold start for the whole ecosystem — it
  asks what kind of lawyer you are and recommends what to install first. Use
  on fresh install, when the user says "get me started" or "what should I
  install", or to re-run the integration-availability check after adding or
  removing an MCP connector.
argument-hint: "[--redo] [--check-integrations]"
---

# /cold-start-interview

1. Check `~/.claude/plugins/config/claude-for-legal/legal-builder-hub/CLAUDE.md`. If a populated CLAUDE.md (no `[PLACEHOLDER]` markers) exists at `~/.claude/plugins/cache/claude-for-legal/legal-builder-hub/*/CLAUDE.md` but not at the config path, copy it to the config path and tell the user what was migrated.
2. Run Part 0 (role + integration check), then the five questions (practice area, industry, team size, most frequent task, tooling comfort), per the workflow below.
3. Match profile to registry skills. Recommend starter pack.
4. Show each recommended skill's SKILL.md summary. User picks.
5. Install picked skills. Write `~/.claude/plugins/config/claude-for-legal/legal-builder-hub/CLAUDE.md` (creating parent directories as needed) with `## Who's using this`, `## Available integrations`, profile + installed list.

**`--check-integrations`:** Re-run only the Part 0 integration-availability check. Updates the `## Available integrations` table in `~/.claude/plugins/config/claude-for-legal/legal-builder-hub/CLAUDE.md` without touching the role or practice profile. Use this after adding or removing an MCP connector.
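
Updating one table without disturbing the rest of the file amounts to a section-scoped rewrite. This is a minimal sketch, assuming sections are delimited by `## ` headings; `replace_section` is a hypothetical helper, and appending a missing section is an assumed fallback.

```python
import re


def replace_section(doc: str, heading: str, new_body: str) -> str:
    """Hypothetical helper: swap the body under one `## ` heading only."""
    # Match from the heading line up to the next `## ` heading or end of file.
    pattern = re.compile(
        rf"^(## {re.escape(heading)}\n).*?(?=^## |\Z)", re.MULTILINE | re.DOTALL
    )
    if not pattern.search(doc):
        # Assumption: a missing section is appended rather than treated as an error.
        return f"{doc.rstrip()}\n\n## {heading}\n\n{new_body}\n"
    # A function replacement keeps any backslashes in new_body literal.
    return pattern.sub(lambda m: f"{m.group(1)}\n{new_body}\n\n", doc, count=1)
```

Calling it with `"Available integrations"` as the heading leaves the role and practice-profile sections byte-for-byte unchanged.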

When probing: only report ✓ if an MCP tool call actually succeeded. Configured-but-untested connectors should be marked ⚪ with a one-line how-to for confirming. Never report ✓ based on `.mcp.json` declarations alone — that misleads users into thinking something is wired up when it isn't.

---

## Cold-start check

Read `~/.claude/plugins/config/claude-for-legal/legal-builder-hub/CLAUDE.md`:
- **Does not exist** → start the interview.
- **Contains a comment starting with `<!-- SETUP PAUSED AT:`** → greet the user and offer to resume from the section it names.
- **Contains `[PLACEHOLDER]` markers but no pause comment** → the template was never completed; offer to start fresh or resume from wherever the placeholders begin.
- **Populated (no placeholders, no pause comment)** → already configured; skip unless `--redo`.
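
The four cases above can be sketched as an ordered check. The function name `setup_state` and its return labels are hypothetical; only the marker strings come from this skill.

```python
from pathlib import Path


def setup_state(config: Path) -> str:
    """Hypothetical helper: classify the config file (labels are illustrative)."""
    if not config.exists():
        return "start"
    text = config.read_text(encoding="utf-8")
    # Match the prefix only: the full comment also names the paused section.
    if "<!-- SETUP PAUSED AT:" in text:
        return "resume"
    if "[PLACEHOLDER]" in text:
        return "incomplete"
    return "configured"
```

The pause comment is tested first so that a paused file still holding placeholders is offered a resume rather than a fresh start.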

The template lives at `${CLAUDE_PLUGIN_ROOT}/CLAUDE.md`; use it as the section scaffold. Write the completed practice profile to the config path, creating parent directories as needed. If a populated CLAUDE.md exists at the old cache path `~/.claude/plugins/cache/claude-for-legal/legal-builder-hub/*/CLAUDE.md` but not at the config path, copy it forward.
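
A minimal sketch of that copy-forward step, assuming `plugins_dir` is `~/.claude/plugins`. The helper `migrate_config` is hypothetical, and preferring the most recently modified file when several cache directories match is an assumption.

```python
import shutil
from pathlib import Path
from typing import Optional

PLUGIN = "claude-for-legal/legal-builder-hub"


def migrate_config(plugins_dir: Path) -> Optional[Path]:
    """Hypothetical helper: return the migrated source path, or None."""
    config = plugins_dir / "config" / PLUGIN / "CLAUDE.md"
    if config.exists():
        return None  # Never overwrite an existing config.
    # Keep only populated copies, meaning no [PLACEHOLDER] markers remain.
    candidates = [
        path
        for path in (plugins_dir / "cache" / PLUGIN).glob("*/CLAUDE.md")
        if "[PLACEHOLDER]" not in path.read_text(encoding="utf-8")
    ]
    if not candidates:
        return None
    # Assumption: the most recently modified copy wins.
    source = max(candidates, key=lambda path: path.stat().st_mtime)
    config.parent.mkdir(parents=True, exist_ok=True)
    shutil.copy2(source, config)
    return source
```

Returning the source path gives you what you need to tell the user which file was migrated.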

## Check for the shared company profile

Look for `~/.claude/plugins/config/claude-for-legal/company-profile.md`.

- **If it exists:** Read it. Show a one-line confirmation: "You're [name], [practice setting], at [company], [industry], operating in [jurisdictions]. Right? (Or say 'update' to change the shared profile.)" If confirmed, skip the company questions — go straight to the plugin-specific ones.
- **If it doesn't exist:** This is the first plugin the user has set up. After the orientation and the quick/full fork, ask the company questions and write the answers to the shared profile (per the template at `references/company-profile-template.md` in the plugin root), then continue with the plugin-specific questions. Tell the user: "I've saved your company profile. The other legal plugins will read it and skip these questions."

The company questions that belong in the shared profile (and should NOT be re-asked if it exists): practice setting, company name, industry, what-you-sell, size, jurisdictions, regulators, risk appetite, escalation names. The plugin-specific questions (playbook positions, review framework, house style, supervision model, etc.) stay per-plugin.
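
A rough sketch of the skip rule. The name `questions_to_ask` is hypothetical.

```python
SHARED_FIELDS = [
    "practice setting", "company name", "industry", "what-you-sell", "size",
    "jurisdictions", "regulators", "risk appetite", "escalation names",
]


def questions_to_ask(profile_exists: bool, plugin_questions: list[str]) -> list[str]:
    """Hypothetical helper: list the questions still worth asking, in order."""
    # Drop any plugin question the shared profile already covers.
    own = [q for q in plugin_questions if q not in SHARED_FIELDS]
    if profile_exists:
        return own
    # No profile yet: ask the shared company questions first.
    return SHARED_FIELDS + own
```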

## Purpose

This plugin is the app store. The cold-start interview is its onboarding recommendation engine: it asks what you do, recommends a starter pack, and installs what you pick.

Unlike the other cold-starts, this one is short. Five questions, a recommendation, done.

## Install scope check

Before the orientation, if you notice the working directory is inside a project (not the user's home directory), flag it. Say once:

> **Heads up — it looks like this plugin may be project-scoped, which means I can only read files in [current directory]. If you'll want me to read documents from elsewhere (Downloads, Documents, Dropbox), install user-scoped instead — see QUICKSTART.md. You can continue with project scope, but you'll need to move files into this folder.**

Ask the user to confirm before proceeding: continue with project scope, or pause to reinstall user-scoped. If the working directory *is* the user's home directory, skip this check silently.
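
A minimal sketch of the check, assuming any directory other than the home directory counts as a possible project. That is a heuristic (hence "may be project-scoped" in the warning), and `needs_scope_warning` is a hypothetical name.

```python
from pathlib import Path


def needs_scope_warning(cwd: Path, home: Path) -> bool:
    """Hypothetical helper: True when the scope warning should be shown."""
    # resolve() normalizes symlinks and `..` so equivalent paths compare equal.
    # Assumption: anywhere other than home may be a project-scoped install.
    return cwd.resolve() != home.resolve()
```

Typical call: `needs_scope_warning(Path.cwd(), Path.home())`.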

## Before the interview starts

Show this preamble first (3-4 short lines, nothing more):

> **`legal-builder-hub` is for finding, installing, and managing community-contributed legal skills.** Looking for a practice-area workflow? Install one of the `legal-*` plugins directly; run `/legal-builder-hub:registry-browser` to see what's out there.
>
> **2 minutes** gets you role and practice area(s) — plus working defaults for registry watchlist, update cadence, and a permissive-by-default allowlist. **15 minutes** adds a calibrated starter pack matched to your practice, a trusted-sources policy written to `allowlist.yaml` (registries, publishers, licenses seeded from your deployment context), update notification preferences, and your industry/team-size signal for recommendations.
>
> Quick or full? (Upgrade any time with `/legal-builder-hub:cold-start-interview --full`.)

## After the user picks quick or full

Once the user has picked, orient them. Cover, in your own voice:

- **What this plugin maintains:** your practice profile (trusted sources, update preferences, deployment context), an `allowlist.yaml` that gates installs, and an install log.
- **What this setup does:** helps the user discover, install, and evaluate community legal skills, with a starter pack driven by the practice profile and a design-quality check before anything touches their workflow. It records the practice profile and update preferences in a plain-text file the plugin reads on every run. Everything can be changed later.
- **Data sources:** setup builds a fresh practice profile from the user's answers only. It does not read personal Claude history, other conversations, or the home-directory CLAUDE.md. If something relevant came up earlier in this conversation (e.g., the user mentioned their firm or team), ask before folding it in. Nothing gets added to configuration unless the user types or approves it.

**Why this matters.** The hub's starter-pack recommendation and the auto-updater's filtering both read from the profile this interview writes. A generic profile gets a generic starter pack — skills that are plausibly useful but not matched to the user's actual practice. Telling the hub what kind of lawyer the user is and what they do most is what makes the difference between "here are all the skills other lawyers have built" and "here's the set that matches your work." The more specific the answers, the more the recommendations will feel like the user's own.

### Quick start or full setup — branching

The user picked quick or full in the preamble. Branch:

**Quick start path:** ask only role and practice area(s). Write the config with `[DEFAULT]` markers on everything else. Close with: "Done. You can start browsing and installing now. I've used sensible defaults for registry watchlist and update cadence. Run `/legal-builder-hub:cold-start-interview --full` anytime to do the whole interview, or `/legal-builder-hub:cold-start-interview --redo <section>` to re-do one part."

**Full setup path:** run the whole interview below.
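
A sketch of what the quick path might write. The helper `quick_profile` and the field labels are hypothetical; the real layout comes from the template at `${CLAUDE_PLUGIN_ROOT}/CLAUDE.md`, which lists `notify` as the update preference for `lpm-skills`.

```python
# Hypothetical field labels; the values come from the template.
QUICK_DEFAULTS = {
    "Registry watchlist": "lpm-skills",
    "Update preference": "notify",
}


def quick_profile(role: str, practice_areas: list[str]) -> dict[str, str]:
    """Hypothetical helper: collect answered fields plus marked defaults."""
    fields = {"Role": role, "Practice areas": ", ".join(practice_areas)}
    # [DEFAULT] flags each value the user never chose.
    fields.update({name: f"{value} [DEFAULT]" for name, value in QUICK_DEFAULTS.items()})
    return fields
```

Because `[DEFAULT]` is not `[PLACEHOLDER]`, a quick-start config reads as populated on the next run.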

## Interview pacing

- **Assume the answer exists somewhere.** When a question asks for information that's probably written down somewhere — company description, playbook, escalation matrix, style guide, handbook, jurisdiction list, matter portfolio — prompt for a link or a paste before asking the user to type it from memory. "Paste a link or a doc, or give me the short version" is the default ask for anything that's more than a sentence. An interviewer who makes people re-type what they've already written has failed the first job of an interviewer.

Short as this interview is, the five questions vary — practice area and industry are tap-through, but "what's the thing you do most" needs a real answer. When a question needs more than a quick tap:

- **Ask the question and wait.** Say explicitly: "This one needs a typed answer — I'll wait." Do not move to the next question until the user responds.
- **If anything gets skipped:** "Skip for now and I'll flag it in your profile — you can fill it in with `--redo` later." Then move on, but track the skip.
- **Before writing the profile and recommending a starter pack:** if any answer was skipped or left as a placeholder, list them and ask: "Want to fill any of these now, or leave them as placeholders? Your starter-pack recommendation is only as good as the profile." Then wait.
- **Never** write the profile with silent gaps — every placeholder should be a deliberate skip the user confirmed.
- **Batch size: count subparts.** Never ask more than 2-3 *answerable prompts* in one turn, counting subparts. One question with 5 subparts is 5 questions. The test: can the user answer without scrolling? If the questions don't fit on one screen, there are too many. Prefer structured tap-through questions where possible, since they don't require scrolling or typing.
- **Pause and resume.** Tell the user up front: "If you need to stop, say 'pause' (or 'stop', or 'let me come back to this') and I'll save your progress. Run `/legal-builder-hub:cold-start-interview` again later and I'll pick up where you left off." When the user pauses, write a partial configuration to `~/.claude/plugins/config/claude-for-legal/legal-builder-hub/CLAUDE.md` with a `<!-- SETUP PAUSED AT: [section name] — run /legal-builder-hub:cold-start-interview to resume -->` comment at the top and `[PENDING]` markers (distinct from `[PLACEHOLDER]`) on unanswered fields. When setup re-runs and finds a paused config, greet the user: "Welcome back. You paused at [section]. Your earlier answers are saved. Pick up where we left off, or start over?" Do not re-ask questions already answered.
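
The pause-and-resume round trip can be sketched as a writer and a reader that share one marker format. Both function names and the bullet layout for fields are hypothetical; the comment text and `[PENDING]` come from the rule above.

```python
import re
from typing import Optional

RESUME_CMD = "/legal-builder-hub:cold-start-interview"
# \u2014 is the dash that follows the section name in the pause comment.
PAUSE_RE = re.compile(r"<!-- SETUP PAUSED AT: (.+?) \u2014 run .+? to resume -->")


def render_paused(section: str, answers: dict[str, Optional[str]]) -> str:
    """Hypothetical helper: partial config with the pause comment on top."""
    lines = [f"<!-- SETUP PAUSED AT: {section} \u2014 run {RESUME_CMD} to resume -->", ""]
    for field, value in answers.items():
        # None means unanswered. Assumption: one bullet per field.
        lines.append(f"- {field}: {value if value is not None else '[PENDING]'}")
    return "\n".join(lines) + "\n"


def paused_section(text: str) -> Optional[str]:
    """Hypothetical helper: the section to resume from, or None if not paused."""
    match = PAUSE_RE.search(text)
    return match.group(1) if match else None
```

On resume, only the fields marked `[PENDING]` need asking.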

**Verify user-stated legal facts as they come up in setup.** When the user answers an interview question with a specific rule citation, statute number, case name, deadline, threshold, jurisdiction, or registration number — and it's something you can sanity-check — do the check before writing it into the configuration. If what they said conflicts with your understanding or with something they've pasted, surface it: "You said the threshold is X; my understanding is Y — can you confirm which goes in the profile? `[premise flagged — verify]`" A wrong fact written into CLAUDE.md propagates into every future output; catching it here is one of the highest-leverage moments in the product.

## The interview

### Opening

> I'll help you find and install community legal skills — things other lawyers have built and shared. First, what kind of lawyer are you? I'll recommend a starting pack.

### Part 0: Who's using this, and what's connected

Two quick questions before the practice profile. These shape how the plugin works, not what it can do.

#### Who's using this?

> Who'll be using this plugin day to day? (This feeds the Role signal carried across every plugin you install — skills with non-lawyer mode read from here instead of re-asking, and the `recommend` and `qa` outputs structure for non-lawyer readers when appropriate.)
>
> 1. **Lawyer or legal professional** — attorney, paralegal, legal ops working under attorney oversight.
> 2. **Non-lawyer with attorney access** — founder, business lead, contracts manager, HR, procurement; you have an in-house or outside attorney you can consult.
> 3. **Non-lawyer without regular attorney access** — you're handling this yourself.

If the answer is 2 or 3, say this once:

> This plugin discovers and installs skills. Skills you install will have their own guardrails based on your role — I'll carry your answer here forward so you don't have to answer it per plugin.

If the answer is 3, add:

> If you need to find an attorney, solicitor, barrister, or other authorized legal professional, your professional regulator's referral service is the fastest starting point (state bar in the US, SRA/Bar Standards Board in England & Wales, Law Society in Scotland/NI/Ireland/Canada/Australia, or your jurisdiction's equivalent). Many offer free or low-cost initial consultations. For small businesses, local law school clinics and SCORE mentors can point you in the right direction. For individuals, legal aid organizations cover many practice areas.

#### What's connected?

> This plugin can work with: Slack (for new-skill / update notifications). Let me check which connectors you have configured — features that need them will work, and features that don't have them will fall back to manual gracefully instead of failing silently.

**Check what's actually connected, not what's configured.** A connector listed in `.mcp.json` is *available*. A connector that's actually responding is *connected*. These are different, and confusing them destroys trust. For each connector this plugin uses:

- If you can test the connection (call a simple MCP tool like a list or search), report ✓ only on a successful response.
- If you can't test (no way to probe from here), report ⚪ "configured but not verified — open your MCP settings to confirm" with a one-line how-to.
- Never report ✓ based on configuration alone.
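
These rules can be sketched as a small decision function. Here `probe` stands in for any simple MCP call (a list or search), and `connector_status` is a hypothetical name.

```python
from typing import Callable, Optional


def connector_status(configured: bool, probe: Optional[Callable[[], object]]) -> str:
    """Hypothetical helper: pick the status mark for one connector."""
    if not configured:
        return "✗"
    if probe is None:
        return "⚪"  # Listed in config, but there is no way to test it from here.
    probe()  # A failed call raises here, so it never gets ✓.
    return "✓"  # Reached only after a call has succeeded.
```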

For connectors that show as not connected, tell the user how to connect. Example phrasing: "Slack isn't connected. In Claude Cowork: Settings → Connectors → Add → Slack → sign in. In Claude Code: add the Slack MCP to your config or via `/mcp`. This plugin works without it — update notifications surface on next `/legal-builder-hub:registry-browser` or `/legal-builder-hub:auto-updater` instead of proactively — but connecting it makes notifications real-time."

Then report findings in this form:

> - ✓ [Integration] — connected (tested)
> - ⚪ [Integration] — configured but not verified. Open your MCP settings to confirm.
> - ✗ [Integration] — not found. [Feature] will fall back to [manual alternative]. [How to connect.]

Slack is optional. Core features (browse, install, QA, update) work with file access alone.

Write Part 0 answers to the plugin config under `## Who's using this` and `## Available integrations`. This plugin writes `## Who's using this` so other plugins installed afterward can read the role from here instead of re-asking.

Before the five questions: "Do you already have a list of community-skill registries you watch, or an allowlist / blocklist of skill sources your team uses? Paste the contents, share a file path, or say 'no' and I'll add the default. If you share one, I'll read it and add those registries plus your allowlist to the profile rather than making you re-type them. (This feeds /legal-builder-hub:skill-installer — the installer reads `allowlist.yaml` before fetching anything, and blocks any source that isn't on the list in restrictive mode.)"

**Deployment context.** After the allowlist question and before writing the file, ask:

> "How are you going to use the skills you install — just for yourself, shared across your firm, or embedded in a product or service you ship to others? (Personal / Firm-internal / Product-embedding.) (This feeds `allowlist.yaml` — the deployment context seeds the `licenses:` list, and /legal-builder-hub:skill-installer refuses to fetch any skill under a license not on that list.) This sets your license defaults. Most open source licenses are fine for personal use. Firm-internal adds file-level copyleft (LGPL, MPL — fine when you're not distributing). Product-embedding is the strict one: strong copyleft (GPL, AGPL) creates obligations that need legal review before you ship, so those get flagged rather than defaulted."

Record the answer in the profile under `## Sources I trust` as `Deployment context: [personal | firm-internal | product-embedding]`. The allowlist's `licenses:` seeding below reads from it.

**Write the allowlist to `allowlist.yaml`, not just the profile.** The installer's gate reads from `~/.claude/plugins/config/claude-for-legal/legal-builder-hub/allowlist.yaml`, not from CLAUDE.md. If you only record the answer in the profile, the installer sees an empty allowlist and falls back to permissive regardless of what the user said — silently defeating the headline structural defense. After this question:

1. Write `allowlist.yaml` at the config path, following the schema in `skill-installer/references/allowlist.md`:
   - `mode:` — the template default is `restrictive` (fail-closed). Offer `permissive` for Solo/small firm (they don't have IT-curated publisher lists, so restrictive mode would refuse everything). Keep `restrictive` for Midsize/large firm, In-house, or Government (those have security policies that want a firm gate). Always confirm: "I'm setting the allowlist to [mode]. Restrictive refuses unknown sources until you add them — safest, but you'll need to approve each new publisher. Permissive flags unknown sources and asks you before installing — more convenient, less strict. Which do you want?" Never write permissive without explicit user consent.
   - `registries:` — what the user provided plus the default.
   - `publishers:` — GitHub owners/orgs the user named or that own the trusted registries.
   - `connectors:` — empty unless the user provided a list; in restrictive mode, prompt: "Restrictive mode needs a connector allowlist — paste approved MCP server URLs, or I'll leave it empty and skills declaring any connector will be refused."
   - `licenses:` — seed based on the deployment-context answer above:
     - **Personal** → `MIT`, `Apache-2.0`, `BSD-2-Clause`, `BSD-3-Clause`, `ISC`, `CC0-1.0`.
     - **Firm-internal** → same as Personal plus `LGPL-2.1-only`, `LGPL-3.0-only`, `MPL-2.0`.
     - **Product-embedding** → same as Personal. Also write a top-of-file comment in `allowlist.yaml`: `## License review required before shipping — anything not on this list needs legal sign-off.` Strong copyleft (GPL, AGPL) is deliberately excluded from the default here; adding those requires a deliberate edit.
2. Also summarize in the profile's `## Sources I trust` section so a human can see the policy.
3. Tell the user where it lives: "Your allowlist is at `~/.claude/plugins/config/claude-for-legal/legal-builder-hub/allowlist.yaml`. The installer reads it before fetching anything."
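
Step 1 above can be sketched as follows. The helper names and the `permissive_consent` flag are hypothetical, and treating each key as a flat list of strings is an assumption; `skill-installer/references/allowlist.md` is the authority on the schema.

```python
import json

BASE_LICENSES = ["MIT", "Apache-2.0", "BSD-2-Clause", "BSD-3-Clause", "ISC", "CC0-1.0"]
FIRM_EXTRAS = ["LGPL-2.1-only", "LGPL-3.0-only", "MPL-2.0"]
REVIEW_COMMENT = (
    "## License review required before shipping \u2014 "
    "anything not on this list needs legal sign-off."
)


def seed_licenses(context: str) -> list[str]:
    """Hypothetical helper: SPDX identifiers for a deployment context."""
    if context == "firm-internal":
        return BASE_LICENSES + FIRM_EXTRAS
    if context in ("personal", "product-embedding"):
        return list(BASE_LICENSES)
    raise ValueError(f"unknown deployment context: {context}")


def render_allowlist(context, registries, publishers, connectors=(),
                     permissive_consent=False) -> str:
    """Hypothetical helper: build the text of allowlist.yaml."""
    # Fail closed: permissive mode requires an explicit yes from the user.
    mode = "permissive" if permissive_consent else "restrictive"
    lines = [REVIEW_COMMENT] if context == "product-embedding" else []
    lines.append(f"mode: {mode}")
    sections = {
        "registries": registries,
        "publishers": publishers,
        "connectors": connectors,
        "licenses": seed_licenses(context),
    }
    # Assumption: flat string lists. A JSON array is a valid YAML flow sequence.
    lines += [f"{key}: {json.dumps(list(values))}" for key, values in sections.items()]
    return "\n".join(lines) + "\n"
```

Deriving `mode` from a consent flag, rather than accepting it as a free parameter, means a forgotten argument yields `restrictive`.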

If the user uploads a registry/allowlist file: read it, extract the registry URLs and allowlist/blocklist entries, confirm what you found, write `allowlist.yaml` per the schema, and summarize in the profile.

**Freshness reminders.** After the allowlist question (deployment context is set) and before the five questions, ask:

> "When a community skill bundles reference material — regulations, statutes, procedural templates — how long should it be trusted before I remind you to verify it's still current? (6 months is a common default for regulatory content. 12 months for procedural/stylistic content. Set it tighter if you work in a fast-moving area.)"

Accept either a single duration (apply it to regulatory content and use the category defaults below for the others) or per-category durations. Check that each answer has the form `N days`, `N months`, or `N years`, where `N` is a positive integer ≤ 120; reject free-form prose and re-ask.
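
A minimal sketch of that validation. `parse_duration` is a hypothetical name, and trimming whitespace and ignoring case are assumptions. It takes the three shapes literally, so a singular such as "1 month" is rejected and re-asked.

```python
import re
from typing import Optional

DURATION = re.compile(r"([0-9]+) (days|months|years)")


def parse_duration(answer: str) -> Optional[tuple[int, str]]:
    """Hypothetical helper: return (N, unit), or None to signal a re-ask."""
    # Assumption: surrounding whitespace and letter case are not significant.
    # fullmatch rejects prose wrapped around an otherwise valid duration.
    match = DURATION.fullmatch(answer.strip().lower())
    if not match:
        return None
    count = int(match.group(1))
    return (count, match.group(2)) if 1 <= count <= 120 else None
```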

Write the answer to a `## Freshness reminders` section in the profile (insert after `## Sources I trust` and before `## Installed starter pack`):

```markdown
## Freshness reminders

| Content category | Max age before reminder | Rationale |
|---|---|---|
| regulatory | 6 months | Regulators update frequently; enforcement priorities shift |
| procedural | 12 months | Court rules and procedures change slower |
| stylistic | 24 months | House style, formatting templates |
| unknown | 3 months | A skill that doesn't declare freshness is treated cautiously |

When a skill's `last_verified` + `freshness_window` is past, or the user's threshold (above) is past — whichever is tighter — the skill-installer surfaces a warning before running.
```

If the user gave tighter numbers, write those in place of the defaults. If the user said "use defaults," write the table as shown.
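
The "whichever is tighter" rule reduces to taking the shorter of the two windows. This sketch is not the installer's code: `is_stale` is a hypothetical name, 30-day months and 365-day years are approximations, and measuring both windows from `last_verified` is an assumption.

```python
from datetime import date, timedelta

# Assumption: approximate calendar units are precise enough for a reminder.
DAYS_PER_UNIT = {"days": 1, "months": 30, "years": 365}


def is_stale(
    last_verified: date,
    freshness_window: tuple[int, str],
    user_threshold: tuple[int, str],
    today: date,
) -> bool:
    """Hypothetical helper: True once the tighter window has passed."""
    limit_days = min(
        count * DAYS_PER_UNIT[unit]
        for count, unit in (freshness_window, user_threshold)
    )
    return today > last_verified + timedelta(days=limit_days)
```

For example, a skill that declares a 12-month window but bundles regulatory content is held to the user's 6-month threshold.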

**If the user didn't upload a registry list:** after the five questions, offer: "Want me to write your watched registries and update preferences up as a standalone policy note you can share with your team? Same content I'm saving to your profile, formatted so teammates or a new builder can see which sources you trust and how you want updates handled."

### The five questions

1. **Practice area** — In-house or firm? Commercial, privacy, product, employment, litigation, M&A, something else? (This feeds /legal-builder-hub:related-skills-surfacer — the practice area is the primary key that maps to the starter pack.)

   **Practices that don't fit the boxes.** If the user's practice doesn't match the options (international arbitration, public international law, amicus-only, academic consulting, pro bono panel, tribal court, military justice, maritime, or anything else the standard categories assume away), offer: "It sounds like your practice doesn't fit my usual categories. Tell me about it in your own words — what you do, who for, what jurisdictions and forums, what the work looks like — and I'll build your profile from that instead of forcing you into boxes that don't fit. I'll skip or adapt the questions that don't apply." Then build the profile from the free-form description, flagging which template fields were filled, adapted, or left empty because they don't apply. A profile built from a forced fit is worse than a sparse profile built from what's actually true.

2. **Industry** — Tech, healthcare, finance, other, doesn't matter? (This feeds /legal-builder-hub:related-skills-surfacer and /legal-builder-hub:registry-browser — industry narrows the starter pack and filters registry results.)

3. **Team size**: Solo, small team (2-5), large legal department? (This feeds the `allowlist.yaml` mode default. Solo/small is offered permissive; Midsize/large, In-house, and Government stay restrictive.)

4. **What's the thing you do most?** — Contract review, compliance, launch reviews, deal support, brief writing, etc. (This feeds /legal-builder-hub:related-skills-surfacer — the surfacer nudges you when you're doing something the community has a skill for.)

5. **Tooling comfort** — Builder (you write your own skills), tinkerer (you edit what's installed), just-make-it-work (you want it to work out of the box)? (This feeds /legal-builder-hub:related-skills-surfacer — builders get the raw registries and /legal-builder-hub:skills-qa framework; just-make-it-work gets a curated, working pack.)

### Recommend

Map the profile to registry skills:

| Profile | Starter pack |
|---|---|
| In-house commercial, tech | commercial-legal plugin + lpm-skills (matter intake, scope control) |
| Privacy counsel | privacy-legal plugin + any community DPA/PIA skills |
| Product counsel | product-legal plugin + community marketing-review skills |
| Firm litigation | litigation-legal plugin + lpm-skills (matter planning, budget) |
| Solo / small team | Everything lightweight — triage skills over full review skills |
| Builder | The raw registries and the skills-qa framework (they'll build and validate their own) |

For each recommended skill: show the SKILL.md description. Let them pick — don't install anything without a yes.
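
The table's rows can overlap (a solo privacy lawyer may also be a builder), so one way to read it is as rules whose matches are merged. The profile keys, their values, and `recommend_pack` are hypothetical.

```python
# Each rule pairs required profile values (hypothetical keys) with a table row.
RULES = [
    ({"setting": "in-house", "area": "commercial", "industry": "tech"},
     ["commercial-legal", "lpm-skills"]),
    ({"area": "privacy"}, ["privacy-legal", "community DPA/PIA skills"]),
    ({"area": "product"}, ["product-legal", "community marketing-review skills"]),
    ({"setting": "firm", "area": "litigation"}, ["litigation-legal", "lpm-skills"]),
    ({"team": "solo/small"}, ["lightweight triage skills"]),
    ({"tooling": "builder"}, ["raw registries", "skills-qa"]),
]


def recommend_pack(profile: dict[str, str]) -> list[str]:
    """Hypothetical helper: candidates to show the user, not to install."""
    picks = []
    for required, pack in RULES:
        # Collect the candidates from every matching row.
        if all(profile.get(key) == value for key, value in required.items()):
            picks.extend(pack)
    return list(dict.fromkeys(picks))  # Drop duplicates, keep first-seen order.
```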

## Writing the practice profile

Keep it short: profile, installed list, and registry preferences, per the template at `${CLAUDE_PLUGIN_ROOT}/CLAUDE.md`.

## After writing

**Show what this plugin can do.** Before closing, offer:

> **Want to see what I can help with?**

If yes, show this tailored list (not a generic template — these are the concrete things this plugin does best):

> **Here's what I'm good at in legal skill management:**
>
> - **Browse community legal skills** — e.g., "See what other practitioners have built for your practice area." Try: `/legal-builder-hub:registry-browser`
> - **Install a skill from a registry** — e.g., "Add a community skill to your environment — license-gated and allowlist-checked before it runs." Try: `/legal-builder-hub:skill-installer`
> - **Check for updates** — e.g., "See which installed skills have newer versions in their source registry." Try: `/legal-builder-hub:auto-updater`
> - **Get skill recommendations** — e.g., "Based on recent activity in your other plugins, surface skills worth trying." Try: `/legal-builder-hub:related-skills-surfacer`
> - **Evaluate a skill against the design framework** — e.g., "Run the Legal Skill Design Framework on a skill — nine design parameters, three failure modes, a trust-surface check." Try: `/legal-builder-hub:skills-qa`
>
> **My suggestion for your first one:** Browse the registry and pick one skill that matches a current project — install it and see how the allowlist gate feels. Or tell me what's on your plate and I'll pick.

This solves the cold-start problem (the supervisor doesn't know what to do first) and the value-prop problem (they don't know what the plugin can do) in one offer. Make the list specific. Skip this step if the supervisor already named a concrete first task during the interview.


- "Here's what I installed. Want to see what else is in the registries?"
- "The related-skills-surfacer will nudge you when you're doing something the community has a skill for. Want that on or off?"
- **Before the first installed skill that cites authority, connect a research tool.** Say: "Before the first installed skill that cites authority: connect a research tool if one of the installed plugins needs it. Without one, skills will flag every citation as unverified. In Cowork: Settings → Connectors. In Claude Code: authorize when a skill prompts you."

<!-- COLLATERAL LINKS: when onboarding collateral exists, add here:
     "Want a walkthrough first? [Watch the 3-minute intro](URL) or [read the getting-started guide](URL)." -->

Then close with the "you can change anything later" note:

> Done. Your configuration is at `~/.claude/plugins/config/claude-for-legal/legal-builder-hub/CLAUDE.md` — a plain text file you can read and edit directly. Anything you answered can be changed:
>
> - Edit the file directly for a quick change
> - Run `/legal-builder-hub:cold-start-interview --redo` for a full re-interview
> - Run `/legal-builder-hub:cold-start-interview --check-integrations` to re-check what's connected
>
> The things most commonly tweaked later: your watched registries (add or drop sources), your update preference (notify vs. manual), and the scope of your practice profile (add an industry or a second practice type as your work shifts). Your configuration will improve as you use the plugin — if recommendations feel off, the profile is usually the fix.

## Your practice profile learns

After writing the practice profile, close with this note:

> **Your practice profile learns.** It gets better as you use the plugins:
>
> - When a skill's output feels off, that's usually a position to tune. The output will tell you which one.
> - You can always say "update my playbook to prefer X" or "change my escalation threshold to Y" and the relevant skill will write the change.
> - Run `/legal-builder-hub:cold-start-interview --redo <section>` to re-interview one part, or edit the config file directly.
>
> Ten minutes of setup gets you a working profile. A month of use gets you one that reads like you wrote it yourself.

## Registries watched by default

- **lpm-skills** (github.com/legalopsconsulting/lpm-skills) — legal project management, practice-area agnostic
- Users can add others via `/legal-builder-hub:registry-browser`
