---
name: customize
description: >
  Guided customization of your Legal Builder Hub profile — change one thing
  without re-running the whole cold-start interview. Adjust practice profile,
  installed starter pack, watched registries, update preferences, or QA
  strictness. Use when the user says "change my [thing]", "add a registry",
  "update my profile", "edit my config", or "customize".
argument-hint: "[section name, or describe what you want to change]"
---

# /customize

## When this runs

The user typed `/legal-builder-hub:customize`. They want to change something
in their Builder Hub profile — a watched registry, update notification
preferences, a practice area for recommendations — without re-running the
whole cold-start interview and without hand-editing YAML.

## What to do

1. **Read the config.** Read
   `~/.claude/plugins/config/claude-for-legal/legal-builder-hub/CLAUDE.md`
   (and `~/.claude/plugins/config/claude-for-legal/company-profile.md` one
   level up). If the plugin config does not exist or still contains
   `[PLACEHOLDER]` values, say:

   > You haven't run setup yet. Run `/legal-builder-hub:cold-start-interview`
   > first — customize is for adjusting a profile you already have.

2. **Show the customizable map.** List what's in the profile, grouped, with a
   one-line summary of the current value:

   - **Company / who you are** — name, industry, jurisdictions, stage, practice
     setting *(shared across all 12 plugins — changes flow through
     `company-profile.md`)*
   - **Your practice profile** — practice areas in scope, used to recommend
     community skills
   - **Installed starter pack** — which plugins and skills are installed via
     the hub, with install source
   - **Watched registries** — GitHub repositories / URLs the hub pulls
     community skills from
   - **Update preferences** — check cadence (daily / weekly / on demand),
     notification channel (Slack / in-session), auto-update vs. prompt
   - **QA strictness** — how aggressively `/skills-qa` flags issues on a candidate
     skill before install (lenient / middle / strict), and which
     failure-mode checks are on
   - **Skill install defaults** — install scope (user / project), whether
     to run `/skills-qa` automatically before install
   - **Integrations** — Slack / document storage status, fallbacks

3. **Ask what they want to change.**

   > What would you like to adjust? Pick a section, or describe the change in
   > your own words.

4. **Make the change.** Show the current value, ask for the new value, explain
   what changes downstream, get the user's confirmation, and then write the
   new value to the config.

   Examples of explaining what changes downstream:
   - *Adding a new watched registry:* "`/registry-browser` will search this registry
     alongside the existing ones. `/auto-updater` will check it on its next run."
   - *QA strictness strict → middle:* "`/skills-qa` will report the same findings
     but not block install on the medium band unless you confirm."
   - *Auto-update on → off:* "The hub will prompt you before applying
     updates instead of applying them automatically."

5. **Route shared-profile changes.** For company name, industry,
   jurisdictions, practice setting, or stage, write to
   `~/.claude/plugins/config/claude-for-legal/company-profile.md` and note:

   > This change affects all 12 plugins — any plugin that reads your
   > jurisdiction footprint now sees [new value].

6. **Close.**

   > Done. Your next output will reflect the change. Anything else? You can
   > run `/legal-builder-hub:customize` anytime.
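
Steps 1 and 5 come down to two file decisions: whether setup has been run, and
which file a change belongs in. A minimal sketch, using the two paths given
in step 1; the function names and the snake_case field keys are hypothetical,
not part of the plugin.

```python
from pathlib import Path

CONFIG_ROOT = Path.home() / ".claude/plugins/config/claude-for-legal"

# Hypothetical keys for the five shared fields named in step 5, plus team size,
# which the hub's CLAUDE.md also takes from company-profile.md.
SHARED_FIELDS = {
    "name", "industry", "jurisdictions", "practice_setting", "stage", "team_size"
}


def needs_setup(root: Path = CONFIG_ROOT) -> bool:
    """Step 1 (hypothetical helper): True if the config is missing or unfilled."""
    config = root / "legal-builder-hub" / "CLAUDE.md"
    if not config.is_file():
        return True
    # Matches both "[PLACEHOLDER]" and "[PLACEHOLDER — ...]".
    return "[PLACEHOLDER" in config.read_text(encoding="utf-8")


def target_file(field: str, root: Path = CONFIG_ROOT) -> Path:
    """Step 5 (hypothetical helper): pick the file a change is written to."""
    if field in SHARED_FIELDS:
        return root / "company-profile.md"
    # Step 4: other changes are written to the plugin config.
    return root / "legal-builder-hub" / "CLAUDE.md"
```

Treating a missing file and a leftover `[PLACEHOLDER]` the same way means both
cases send the user to `/legal-builder-hub:cold-start-interview`.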
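
The show, confirm, write sequence in step 4 could look like the following
sketch. It works on `**Key:** value` lines, as in the practice profile section
of the hub's `CLAUDE.md`; `change_field` and its `confirm` callback are
hypothetical.

```python
import re
from typing import Callable


def change_field(
    text: str, key: str, new_value: str, confirm: Callable[[str], bool]
) -> str:
    """Hypothetical helper: change one setting, leaving all other text intact."""
    # Match a setting on its own "**Key:** value" line.
    pattern = re.compile(rf"^\*\*{re.escape(key)}:\*\* (.*)$", re.MULTILINE)
    match = pattern.search(text)
    if match is None:
        raise KeyError(key)
    # Show the current and proposed values; change nothing without a yes.
    if not confirm(f"{key}: {match.group(1)} -> {new_value}"):
        return text
    # Splice in the new value at the position of the old one.
    return text[: match.start(1)] + new_value + text[match.end(1) :]


# Sample config text; the lambda stands in for the user saying yes.
profile = "**Practice type:** in-house commercial\n**Tooling comfort:** builder\n"
updated = change_field(
    profile, "Tooling comfort", "tinkerer", confirm=lambda summary: True
)
```

Replacing only the matched value, rather than regenerating the file, keeps the
edit to a single field.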

## Guardrails

- **Never delete a section.** If the user wants to "remove" a watched
  registry, offer to mark it `[Paused]` and explain that pausing keeps the
  install history but stops update checks.
- **Flag internal inconsistency.** If the change would make the profile
  inconsistent (e.g., auto-update on while the QA checks are off, or a
  practice profile that doesn't match any installed plugin), flag the tension.
- **Flag guardrail degradation.** The Legal Skill Design Framework checks
  (nine design parameters, three legal failure modes, trust-surface check)
  are what `/skills-qa` exists to run, so turning them off defeats the point.
  If the user wants to lower strictness, recommend the middle setting rather
  than disabling the checks.
- **One change at a time.** Don't re-ask the whole interview.
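
One way to apply the two flagging guardrails is to build the proposed profile
first and collect warnings before writing it. A minimal sketch covering only
the cases named in the guardrails; `Profile`, its fields, `tensions`, and the
sample practice area are hypothetical.

```python
from dataclasses import dataclass, replace


@dataclass(frozen=True)
class Profile:
    """Hypothetical in-memory view of the relevant settings."""

    auto_update: bool
    qa_checks_on: bool
    practice_areas: frozenset[str]
    # Assumption: practice areas covered by the installed plugins.
    installed_areas: frozenset[str]


def tensions(p: Profile) -> list[str]:
    """Hypothetical helper: return warnings to show; it never blocks a change."""
    found = []
    if p.auto_update and not p.qa_checks_on:
        found.append("auto-update is on while the QA checks are off")
    if not p.practice_areas & p.installed_areas:
        found.append("practice profile matches no installed plugin")
    if not p.qa_checks_on:
        found.append("QA checks disabled; recommend the middle setting")
    return found


# Hypothetical profile and a proposed change that turns the QA checks off.
current = Profile(True, True, frozenset({"privacy"}), frozenset({"privacy"}))
warnings = tensions(replace(current, qa_checks_on=False))
```

Returning warnings instead of raising an error matches the "flag" wording: the
user hears about the tension and still decides.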
