---
name: disable
description: >
  Disable a community skill installed through the hub without removing its
  files. Use when the user wants to temporarily quiet a community skill
  ("disable [skill]"), stop its hooks from firing while keeping its config,
  or re-enable a previously disabled skill.
argument-hint: "[skill name]"
---

# /disable

Run the `disable` workflow from the `skill-manager` reference skill against the
named skill.

What disable does:

- Renames the skill's `SKILL.md` to `SKILL.md.disabled` so Claude no longer
  discovers it as an active skill. Files, references, templates, and config
  stay in place.
- If the skill ships hooks in `hooks/hooks.json`, also renames that file to
  `hooks.json.disabled` so no automatic triggers fire while the skill is
  disabled.
- Logs the action to
  `~/.claude/plugins/config/claude-for-legal/legal-builder-hub/install-log.yaml`.
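
The two renames above can be sketched as follows. This is a minimal
illustration, not the `skill-manager` workflow itself: the file names come from
the list, while `plan_disable`, `apply_renames`, `skill_dir`, and the overwrite
check are hypothetical. Logging is left out because this file does not define
the `install-log.yaml` entry format.

```python
from pathlib import Path

# File names are from the list above; helper names are hypothetical.
TOGGLED_FILES = ("SKILL.md", "hooks/hooks.json")
SUFFIX = ".disabled"


def plan_disable(skill_dir: Path) -> list[tuple[Path, Path]]:
    """Return (source, target) renames without touching the filesystem."""
    sources = [skill_dir / name for name in TOGGLED_FILES]
    # A skill with no hooks/hooks.json yields only the SKILL.md rename.
    return [(s, s.with_name(s.name + SUFFIX)) for s in sources if s.is_file()]


def apply_renames(plan: list[tuple[Path, Path]]) -> None:
    """Perform the planned renames; every other file stays in place."""
    # Assumption: refuse to overwrite. Check all targets before renaming any.
    for _, target in plan:
        if target.exists():
            raise FileExistsError(target)
    for source, target in plan:
        source.rename(target)
```

Separating the plan from the rename leaves a point at which the paths can be
shown for confirmation. The overwrite check matters because `Path.rename` on
Unix silently replaces an existing target file.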

Safety rules:

1. **Only disable community skills installed through this hub.** Run the same
   check as uninstall: consult the install log and the table of installed
   skills in `CLAUDE.md`.
2. **Never disable a first-party plugin's skill.** These are off-limits.
3. **Confirm before renaming.** Show the paths to be renamed and wait for an
   explicit `yes`.
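
A minimal sketch of the three rules as one gate, assuming each skill's most
recent action has already been read from the install log. The function
`may_disable` and all of its parameters are hypothetical; `skill-manager`
defines the actual check: the name must appear in the install log with a
most-recent action of `install` or `enable`, and the skill's files must resolve
to a path outside the built-in plugin directories.

```python
from collections.abc import Callable, Mapping, Sequence
from pathlib import Path


# Hypothetical helper and parameters; not part of skill-manager.
def may_disable(
    skill: str,
    last_action: Mapping[str, str],
    first_party_dirs: Sequence[Path],
    paths: Sequence[Path],
    ask: Callable[[str], str] = input,
) -> bool:
    """Return True only if every safety rule passes and the user says yes."""
    # Rule 2 runs first, so it wins even if the name is also in the log.
    if any(
        path.resolve().is_relative_to(plugin_dir.resolve())
        for path in paths
        for plugin_dir in first_party_dirs
    ):
        raise PermissionError(f"{skill} is a first-party skill")
    # Rule 1: the most recent log action must be install or enable.
    if last_action.get(skill) not in ("install", "enable"):
        raise PermissionError(f"{skill} is not an active install from this hub")
    # Rule 3: show the paths; any reply other than "yes" counts as a refusal.
    listing = "\n".join(f"  {path}" for path in paths)
    reply = ask(f"About to rename:\n{listing}\nType yes to continue: ")
    return reply.strip() == "yes"
```

Rule violations raise before any prompt appears, so the user is never asked to
confirm a rename that the rules forbid.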

To re-enable, run the command again with the same skill name. The
`skill-manager` workflow recognizes a disabled skill and reverses the renames.
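
The command tells which direction to go from the install log: a skill whose
most recent log action is `disable` is offered a re-enable. The sketch below
uses that signal; `skill_state` and `plan_reenable` are hypothetical names.

```python
from pathlib import Path

SUFFIX = ".disabled"


# Hypothetical helper. State comes from the most recent install-log action.
def skill_state(last_action: str) -> str:
    """Return "enabled" or "disabled" based on the most recent log action."""
    if last_action == "disable":
        return "disabled"
    if last_action in ("install", "enable"):
        return "enabled"
    # Any other action, such as uninstall: stop instead of guessing.
    raise ValueError(f"cannot act on a skill whose last action is {last_action}")


# Hypothetical helper.
def plan_reenable(skill_dir: Path, last_action: str) -> list[tuple[Path, Path]]:
    """Return (source, target) renames that strip the .disabled suffix."""
    if skill_state(last_action) != "disabled":
        return []
    targets = [skill_dir / "SKILL.md", skill_dir / "hooks" / "hooks.json"]
    pairs = [(t.with_name(t.name + SUFFIX), t) for t in targets]
    # Agent files are renamed on disable too, so reverse those as well.
    for source in sorted((skill_dir / "agents").glob(f"*.md{SUFFIX}")):
        pairs.append((source, source.with_name(source.name.removesuffix(SUFFIX))))
    # Skip the hooks file when the skill never shipped one.
    return [(source, target) for source, target in pairs if source.is_file()]
```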

> Detailed uninstall, disable, and re-enable workflows live in the
> `skill-manager` reference skill. Load it before doing substantive work.
