---
name: registry-browser
description: >
  Search watched registries for community legal skills, showing matches with
  descriptions and offering to show the full SKILL.md before install. Use when
  the user says "browse", "search skills", "find a skill for", "what's out
  there for", or wants to add a new registry to the watchlist.
argument-hint: "[search query]"
---

# /registry-browser

1. Load the watched registries list from `~/.claude/plugins/config/claude-for-legal/legal-builder-hub/CLAUDE.md`.
2. Use the workflow below.
3. Search each registry. Show matches with descriptions.
4. Offer to show the full SKILL.md for any match.

---

## Purpose

Find skills across the watched registries. Search, preview, decide.

## Load context

Read the watched registries list from `~/.claude/plugins/config/claude-for-legal/legal-builder-hub/CLAUDE.md`.

## Workflow

### Step 1: Fetch registry indexes

For each watched registry:

- GitHub repos: fetch the `skills/` directory listing, then read the frontmatter (name + description) of each `SKILL.md`.
- Marketplace-style registries: fetch the index.
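
For GitHub repos, the index needs only two frontmatter fields per skill. A minimal sketch of extracting them, assuming flat `key: value` frontmatter with optional folded (`>`) values like the one at the top of this file. The helper name `parse_frontmatter` is hypothetical, and it handles only that small subset of YAML.

```python
def parse_frontmatter(text):
    """Hypothetical helper: return name + description from a SKILL.md, or None."""
    lines = text.splitlines()
    if not lines or lines[0].strip() != "---":
        return None  # file does not open with a frontmatter block

    fields, key = {}, None
    for line in lines[1:]:
        if line.strip() == "---":
            break  # closing delimiter reached
        if line.startswith((" ", "\t")) and key:
            # Indented line: continuation of the current value, joined with a space.
            fields[key] = f"{fields[key]} {line.strip()}".strip()
        elif ":" in line:
            # Assumption: flat keys only, no nested mappings or lists.
            raw_key, _, value = line.partition(":")
            key, value = raw_key.strip(), value.strip()
            fields[key] = "" if value == ">" else value.strip('"')
    else:
        return None  # frontmatter was never closed

    return {
        "name": fields.get("name", ""),
        "description": fields.get("description", ""),
    }
```

A full YAML parser is the safer choice when one is available, since community skills may use syntax this subset ignores.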

Cache the index locally (`references/registry-cache.json`) so browsing is fast. Refresh the cache when it is more than 7 days old or when the user asks.
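
One way the cache rule could look, as a sketch. It assumes the file's modification time stands in for the cache age; `load_index` and the `fetch_index` callable (which would return the combined, JSON-serializable index) are hypothetical names.

```python
import json
import time
from pathlib import Path

CACHE_PATH = Path("references/registry-cache.json")
MAX_AGE_SECONDS = 7 * 24 * 60 * 60  # 7 days


def load_index(fetch_index, force=False, path=CACHE_PATH):
    """Hypothetical helper: serve the cache if fresh, otherwise refetch and rewrite it."""
    if not force and path.exists():
        # Assumption: file mtime reflects when the index was last fetched.
        age = time.time() - path.stat().st_mtime
        if age <= MAX_AGE_SECONDS:
            return json.loads(path.read_text(encoding="utf-8"))

    # Cache is missing, stale, or the user asked for a refresh (force=True).
    index = fetch_index()
    path.parent.mkdir(parents=True, exist_ok=True)
    path.write_text(json.dumps(index, indent=2), encoding="utf-8")
    return index
```

Using the modification time avoids assuming a cache schema, but copying or checking out the file can reset it. Storing a timestamp inside the JSON would avoid that.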

### Step 2: Search

Match the query against skill names and descriptions. Simple keyword matching is fine: the indexes are small enough that fuzzy search is overkill.

If the registry organizes skills by category, also offer browsing by category.
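
A minimal sketch of keyword search with an optional category filter. It assumes each index entry is a dict with `name`, `description`, and an optional `category` key, and that every query term must match (case-insensitive substring). The `search` helper and these field names are hypothetical.

```python
def search(index, query, category=None):
    """Hypothetical helper: return entries containing every term in the query."""
    terms = query.lower().split()
    matches = []
    for skill in index:
        # Assumption: "category" is present only if the registry uses categories.
        if category and skill.get("category") != category:
            continue
        haystack = f"{skill['name']} {skill['description']}".lower()
        # An empty query has no terms, so all() is True and every entry passes.
        if all(term in haystack for term in terms):
            matches.append(skill)
    return matches
```

Passing an empty query with a category, such as `search(index, "", category="litigation")` (an illustrative category name), lists that whole category.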

### Step 3: Present matches

```markdown
## Search: "[query]"

**Found [N] skills across [M] registries:**

### [skill-name]
**From:** [registry name]
**Description:** [from frontmatter]
[View full SKILL.md] [Install]

### [skill-name]
[...]
```
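
The template can be filled mechanically. A sketch, assuming each match is a dict with `name`, `registry`, and `description` keys and that `[M]` counts the registries that produced at least one match. The `render_matches` helper and field names are hypothetical.

```python
def render_matches(query, matches):
    """Hypothetical helper: format matches using the results template."""
    # Assumption: M = distinct registries among the matches, not all those searched.
    registries = {match["registry"] for match in matches}
    lines = [
        f'## Search: "{query}"',
        "",
        f"**Found {len(matches)} skills across {len(registries)} registries:**",
    ]
    for match in matches:
        # One block per skill, separated from the previous block by a blank line.
        lines += [
            "",
            f"### {match['name']}",
            f"**From:** {match['registry']}",
            f"**Description:** {match['description']}",
            "[View full SKILL.md] [Install]",
        ]
    return "\n".join(lines)
```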

### Step 4: Preview

On "view full SKILL.md": fetch and show the whole file. The user reads it before deciding to install. No surprises.

### Step 5: Add a registry

If the user has a URL for a registry that is not in the watchlist:

1. Fetch it and validate that it's a skills repo (it has a `skills/` or `.claude-plugin/` directory).
2. Show what's in it.
3. Once the user confirms, add it to the watched registries list in `~/.claude/plugins/config/claude-for-legal/legal-builder-hub/CLAUDE.md`.
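
The validation in step 1 might look like this sketch, assuming the URL points to a public GitHub repo, the marker directories sit at the repo root, and `owner` and `repo` have already been parsed from the URL. It uses the GitHub REST contents endpoint unauthenticated; both helper names are hypothetical.

```python
import json
from urllib.request import Request, urlopen

MARKER_DIRS = {"skills", ".claude-plugin"}


def list_root(owner, repo):
    """Hypothetical helper: fetch the repo's top-level listing from GitHub."""
    # Assumption: public repo, so no auth token is sent.
    url = f"https://api.github.com/repos/{owner}/{repo}/contents"
    request = Request(url, headers={"Accept": "application/vnd.github+json"})
    with urlopen(request, timeout=10) as response:
        return json.load(response)


def looks_like_skills_repo(entries):
    """Hypothetical helper: True if a marker directory exists at the top level."""
    # Only directories count; a plain file named "skills" does not qualify.
    dirs = {entry["name"] for entry in entries if entry["type"] == "dir"}
    return bool(dirs & MARKER_DIRS)
```

Calling `looks_like_skills_repo(list_root(owner, repo))` checks structure only. It says nothing about quality. The user sees the contents before confirming.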

## Default registries

- **lpm-skills**: 14 legal project management skills. Practice-agnostic. Good starting point.
- Others can be added as the ecosystem grows.

## What this skill does not do

- Install anything. It browses; `skill-installer` installs.
- Rate or review skills. It shows you the SKILL.md; you judge.
- Search the whole internet. It searches only watched registries.
