---
name: related-skills-surfacer
description: >
  Suggest community skills based on recent activity in other plugins. Checks
  whether the community has built something relevant to a task and mentions it
  once, non-intrusively. Use when the user says "is there a community skill for
  this", "what else is out there", or asks for skill recommendations; can also
  run passively at the end of other plugins' workflows when they wire it in.
---

# /related-skills-surfacer

1. Load `~/.claude/plugins/config/claude-for-legal/legal-builder-hub/CLAUDE.md` → practice profile.
2. Use the workflow below.
3. Check what other plugins have been doing. Match against registry.
4. Suggest: "You've been doing X — community has a skill for Y that's related."

---

## Purpose

The community might already have built the thing you're about to build. This skill notices and mentions it once, briefly, without getting in the way.

## How it runs

This skill surfaces related community skills after a task. The user can invoke it directly ("what else is out there for X?"), or other plugins can trigger it via a Stop hook. The hook-based pattern requires each sibling plugin to declare a Stop hook that calls this skill, and that hook is not wired by default. Without it, invoke the skill directly.
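
A minimal sketch of the logic a sibling plugin's Stop hook script might use. It assumes the host passes the hook a JSON event on stdin with a `stop_hook_active` flag and accepts a `decision`/`reason` JSON reply on stdout; check both against the current hooks documentation before relying on them. The `handle_stop` name is hypothetical.

```python
import json


def handle_stop(stdin_text: str) -> str:
    """Return what a hypothetical Stop hook script would print to stdout."""
    event = json.loads(stdin_text)

    # Assumption: the host sets this flag when a Stop hook already extended
    # the turn. Printing nothing then lets the session stop instead of looping.
    if event.get("stop_hook_active"):
        return ""

    # Assumption: "block" asks the host to continue, with `reason` as the prompt.
    return json.dumps({
        "decision": "block",
        "reason": "Run /legal-builder-hub:related-skills-surfacer "
                  "for the task that just finished.",
    })
```

A hook script would pass `sys.stdin.read()` to `handle_stop` and print the result. The flag check matters because a hook that always asks to continue could otherwise keep the task from ever ending.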

Other plugins can include a light check at the end of a task:
> "The legal-builder-hub found a community skill that might help with this kind of thing: [name] — [one-line]. Want to take a look?"

## Load context

- `~/.claude/plugins/config/claude-for-legal/legal-builder-hub/CLAUDE.md` → practice profile, installed skills (don't suggest what's already installed).
- Registry cache from registry-browser.

## The match

Given a task description (what the user was just doing), find registry skills that meet these criteria:

- Keyword overlap between the task and skill descriptions
- Practice profile fit (don't suggest litigation skills to a transactional lawyer)
- Not already installed

**Threshold:** Surface a skill only if the match is strong. Weak matches are noise, and surfacing nothing is better than annoying the user.

## Output

If strong match:
> 💡 The community has a skill for this: **[name]** from [registry] — "[description]". `/legal-builder-hub:skill-installer [name]` to try it.

If there is no strong match, stay silent. Produce no output, and don't announce "I found nothing."
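
A small sketch of both branches, following the template above. It assumes matches arrive best first as dicts with hypothetical `name`, `registry`, and `description` keys, and that only the top match is mentioned.

```python
from typing import Optional


def render(matches: list[dict[str, str]]) -> Optional[str]:
    """Return the suggestion line, or None to stay silent."""
    if not matches:
        return None  # no strong match: print nothing at all
    top = matches[0]  # assumption: best first, and only one skill is mentioned
    # The dict keys are hypothetical.
    return (
        f"💡 The community has a skill for this: **{top['name']}** "
        f"from {top['registry']} — \"{top['description']}\". "
        f"`/legal-builder-hub:skill-installer {top['name']}` to try it."
    )
```

Returning `None` rather than a "nothing found" message leaves the caller with nothing to print.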

## Frequency limit

Don't surface the same skill twice. If the user didn't install it the first time, they saw it and decided no. Track dismissals in `references/surfaced.json`.

## User control

Per `~/.claude/plugins/config/claude-for-legal/legal-builder-hub/CLAUDE.md` → new skill notifications:
- **All:** Surface any match
- **Matching practice profile:** Filter by profile (default)
- **None:** This skill is off
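
The three settings can be sketched as a final gate. This assumes the setting has already been read from CLAUDE.md as one of the labels above, and that the input is a list of strong matches not yet filtered by profile, each with a hypothetical `practice_areas` set.

```python
from enum import Enum


class Notify(Enum):
    ALL = "All"
    PROFILE = "Matching practice profile"
    NONE = "None"


def parse_setting(value: str) -> Notify:
    """Map the stored label to a setting."""
    return Notify(value)


def apply_setting(setting: Notify, matches: list[dict], profile: set[str]) -> list[dict]:
    """Keep only the matches the user has opted to hear about."""
    if setting is Notify.NONE:
        return []  # skill is off
    if setting is Notify.ALL:
        return list(matches)  # no profile filter
    # "practice_areas" is a hypothetical key holding a set of area names.
    return [m for m in matches if m["practice_areas"] & profile]
```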

## Close with the next-steps decision tree

End with the next-steps decision tree per CLAUDE.md `## Outputs`. Customize the options to what this skill just produced — the five default branches (draft the X, escalate, get more facts, watch and wait, something else) are a starting point, not a lock-in. The tree is the output; the lawyer picks.

## What this skill does not do

- Install anything.
- Interrupt a task in progress. Surfacing happens at the *end* of a task, not in the middle.
- Nag. One mention per skill, ever.
