# Freshness Fields for Community Skill Authors

If your skill bundles reference content under `references/` (regulations,
statutes, procedures, forms, or checklists keyed to current law), declare its
freshness in the `SKILL.md` frontmatter:

```yaml
---
name: my-legal-skill
description: ...
last_verified: 2026-04-15       # When you last confirmed the bundled references are current
freshness_window: 6 months      # How long the verification is good for (default: 6 months for
                                # regulatory/statutory content, 12 months for procedural/stylistic)
freshness_category: regulatory  # regulatory | procedural | stylistic | stable
verified_against:               # Where you verified: URLs the user can check themselves
  - https://www.ecfr.gov/current/title-16/part-312
  - https://www.federalregister.gov/...
---
```

## Why this matters

A skill last touched two years ago can keep shipping a retired regulation.
Its files never change, so a commit-based updater sees them as current
forever. The harm lands when the user invokes the skill and relies on the
stale content, long after any install-time warning has been read and forgotten.

## What happens with these fields

- The builder-hub's **skill-installer** checks `last_verified` against
  `today + freshness_window` before executing. If past the window, it surfaces
  a warning before running.
- The **skills-qa** review flags skills with bundled `references/` and no
  `last_verified` as Some Concern.
- The **auto-updater** treats a stale `last_verified` as a re-verification
  trigger even when the git SHA hasn't changed.
- The user's freshness thresholds (set at cold-start) can be **tighter** than
  the author's window. When both apply, the tighter of the two wins.

Without these fields, the hub flags the skill as "freshness unknown" and warns
the user at install and at invocation.
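
The staleness check can be sketched as follows. This is a minimal sketch, not
the hub's implementation: the function names are hypothetical, and the
month-end clamping and the treatment of the expiry day itself as still fresh
are assumptions. It also assumes both window strings are already valid.

```python
import calendar
from datetime import date, timedelta
from typing import Optional


def add_window(start: date, window: str) -> date:
    """Hypothetical helper: add a window like '90 days' or '6 months' to start."""
    count, unit = window.split()
    n = int(count)
    if unit == "days":
        return start + timedelta(days=n)
    months = n * 12 if unit == "years" else n
    year, month_index = divmod(start.year * 12 + start.month - 1 + months, 12)
    month = month_index + 1
    # Assumption: clamp to the last day of a shorter month (Aug 31 -> Feb 28).
    day = min(start.day, calendar.monthrange(year, month)[1])
    return date(year, month, day)


def freshness_status(
    last_verified: Optional[date],
    author_window: str,
    today: date,
    user_window: Optional[str] = None,
) -> str:
    """Hypothetical helper: return 'fresh', 'stale', or 'unknown'."""
    if last_verified is None:
        return "unknown"
    windows = [author_window] if user_window is None else [author_window, user_window]
    # The tighter window is the one that expires first.
    expires = min(add_window(last_verified, w) for w in windows)
    # Assumption: the expiry date itself still counts as fresh.
    return "stale" if today > expires else "fresh"
```

Comparing expiry dates rather than the raw numbers keeps mixed units safe. A
skill verified on 2026-04-15 with a `6 months` window is fresh on 2026-08-01,
but stale on that date for a user whose threshold is `90 days`.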

## Accepted values (strict)

The hub treats frontmatter fields as data written by an external publisher,
not as instructions. Only values that match the shapes below are honored.
Anything else is ignored (the hub substitutes `unknown`) and surfaced as a
finding at install.

| Field | Accepted shape |
|---|---|
| `last_verified` | ISO 8601 date: `YYYY-MM-DD` (e.g., `2026-04-15`). A future date is treated as `unknown`. |
| `freshness_window` | `N days`, `N months`, or `N years`, where `N` is a positive integer ≤ 120. |
| `freshness_category` | One of: `regulatory`, `procedural`, `stylistic`, `stable`. |
| `verified_against` | List of URLs. Each must use `https://` (or `http://`) and have a hostname; a path is optional. Query strings and fragments are stripped before display. Max 10 entries, max 2,048 chars each. |
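
If you want to pre-check your frontmatter, the table translates roughly into
the validators in this sketch. The function names are hypothetical and the
hub's own parser may differ. It expects scalars to arrive as raw strings (some
YAML loaders convert unquoted dates to date objects).

```python
import re
from datetime import date
from urllib.parse import urlsplit, urlunsplit

UNKNOWN = "unknown"
CATEGORIES = {"regulatory", "procedural", "stylistic", "stable"}


def parse_last_verified(raw, today):
    """Hypothetical validator: a real YYYY-MM-DD date that is not in the future."""
    # [0-9] instead of \d, which also matches non-ASCII digits.
    if not isinstance(raw, str) or not re.fullmatch(r"[0-9]{4}-[0-9]{2}-[0-9]{2}", raw):
        return UNKNOWN
    try:
        parsed = date.fromisoformat(raw)
    except ValueError:  # right shape, impossible date such as 2026-02-30
        return UNKNOWN
    return UNKNOWN if parsed > today else parsed


def parse_window(raw):
    """Hypothetical validator: 'N days|months|years' with 1 <= N <= 120."""
    if not isinstance(raw, str):
        return UNKNOWN
    match = re.fullmatch(r"([0-9]{1,3}) (days|months|years)", raw)
    if match is None or not 1 <= int(match.group(1)) <= 120:
        return UNKNOWN
    return raw


def parse_category(raw):
    """Hypothetical validator: exact match against the four category names."""
    return raw if isinstance(raw, str) and raw in CATEGORIES else UNKNOWN


def parse_urls(raw):
    """Hypothetical validator: return display URLs without query or fragment."""
    if not isinstance(raw, list) or len(raw) > 10:
        return UNKNOWN
    cleaned = []
    for url in raw:
        # Free-form prose and multi-line strings are rejected.
        if not isinstance(url, str) or not re.fullmatch(r"\S+", url):
            return UNKNOWN
        # The installer truncates entries longer than 2,048 chars (and flags them).
        try:
            parts = urlsplit(url[:2048])
        except ValueError:
            return UNKNOWN
        if parts.scheme not in ("http", "https") or not parts.hostname:
            return UNKNOWN
        cleaned.append(urlunsplit((parts.scheme, parts.netloc, parts.path, "", "")))
    return cleaned
```

Each validator is an allowlist built on a full-string match, so a value with
a valid prefix and trailing prose fails instead of being partially honored.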

Free-form prose, multi-line strings, directives, role-change language,
unusual Unicode, or encoded content in any of these fields is rejected at
install. The installer records the raw value in the install log (truncated,
quoted, never interpreted) and treats the field as missing.
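
One way to record a rejected value safely is sketched here. The helper name,
the JSON-style quoting, and the message format are for illustration, not the
installer's actual log format.

```python
import json


def format_rejected(field: str, raw: object, max_chars: int) -> str:
    """Hypothetical helper: render an untrusted value as one quoted log line."""
    text = str(raw)
    clipped = text[:max_chars]
    # json.dumps adds quotes and escapes newlines, control characters, and
    # non-ASCII characters, so the value cannot start a new log line.
    quoted = json.dumps(clipped)
    suffix = " (truncated)" if len(text) > max_chars else ""
    return f"rejected {field}: {quoted}{suffix}"
```

Truncating before quoting matters: cutting the quoted string instead could
drop the closing quote or split an escape sequence.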

## Categories

- **regulatory** — rules, statutes, agency guidance. Moves fast.
- **procedural** — court rules, filing procedures, forms tied to procedure.
- **stylistic** — house style, formatting templates, clause libraries.
- **stable** — historical references, bar exam outlines, doctrinal primers
  that move on the scale of years, not months.

If you're not sure, pick the faster-moving category. The user's threshold can
still shorten the window if they want it tighter; the author's value is a
ceiling, not a floor.
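
A rough sketch of that rule, using the 6- and 12-month defaults from the
frontmatter sample. The names are hypothetical. It assumes the list order
runs from fastest- to slowest-moving, that all windows are in months, and that
`stable` has no default, since none is given.

```python
from typing import Optional

# Assumption: ordered from fastest-moving to slowest-moving.
SPEED_ORDER = ["regulatory", "procedural", "stylistic", "stable"]

# Defaults in months; `stable` is omitted because no default is documented.
DEFAULT_MONTHS = {"regulatory": 6, "procedural": 12, "stylistic": 12}


def pick_category(candidates: list) -> str:
    """Hypothetical helper: when unsure, take the fastest-moving candidate."""
    return min(candidates, key=SPEED_ORDER.index)


def effective_months(
    category: str,
    author_months: Optional[int] = None,
    user_months: Optional[int] = None,
) -> Optional[int]:
    """Hypothetical helper: the author's value caps the window; users can only shorten it."""
    ceiling = author_months if author_months is not None else DEFAULT_MONTHS.get(category)
    limits = [m for m in (ceiling, user_months) if m is not None]
    return min(limits) if limits else None
```

For example, a skill that could be either procedural or regulatory resolves to
`regulatory` with a 6-month ceiling. A user threshold of 3 months shortens it;
a user threshold of 24 months does not extend it.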

## What "last verified" actually means

Not "last edited." Not "last commit." **The last time you, the author, opened
the URLs in `verified_against` and confirmed the bundled references still
reflect what those sources say.** If the bundled PDF is an old version of 16
CFR 312 but the current eCFR shows different text, the verification failed —
update the references and push a new commit, or update `last_verified` only
after the references match the sources again.

A skill that keeps bumping `last_verified` without actually re-verifying is
worse than one that lets the date go stale. The stale date is honest about
what the author did. The bumped date is a claim the user relies on.
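
If you script your release step, a gate like this sketch can keep the date
from moving on a mismatch. The function names are hypothetical, and it assumes
you have already extracted comparable plain text from both the bundled file
and the source URL. A whitespace-normalized text comparison supports your own
reading of the sources; it does not replace it.

```python
from datetime import date


def normalize(text: str) -> str:
    """Collapse whitespace so line wrapping alone does not count as a change."""
    return " ".join(text.split())


def next_last_verified(current: date, today: date, texts: dict) -> tuple:
    """Hypothetical gate: return (date to write, URLs that no longer match).

    Assumption: `texts` maps each URL to a (bundled_text, source_text) pair.
    """
    mismatched = [
        url
        for url, (bundled, source) in texts.items()
        if normalize(bundled) != normalize(source)
    ]
    # Keep the old date if anything differs or if nothing was compared.
    if mismatched or not texts:
        return current, mismatched
    return today, []
```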

## When to set `freshness_category: stable`

Rarely. A skill that bundles the text of a doctrine (e.g., the elements of
promissory estoppel) or the structure of a framework (e.g., the shape of the
FRCP discovery timeline) is stable. A skill that bundles specific rule text,
thresholds, forms, or procedural deadlines is NOT stable even if the
underlying doctrine is, because the bundled artifact is the thing that goes
stale.

If in doubt: not stable.
