---
name: uninstall
description: >
  Uninstall a community skill that was installed via the hub. Confirms before
  deleting files, refuses to touch first-party plugin skills, and logs every
  action. Use when the user wants to fully remove a community skill
  ("uninstall [skill]", "remove this skill") rather than just disable it.
argument-hint: "[skill name]"
---

# /uninstall

Run the `uninstall` workflow from the `skill-manager` reference skill against
the named skill.

Safety rules:

1. **Only uninstall community skills installed through this hub.** Check
   `~/.claude/plugins/config/claude-for-legal/legal-builder-hub/install-log.yaml`
   and the installed starter pack table in `CLAUDE.md`. If the skill is not
   recorded there, refuse and tell the user.
2. **Never uninstall a first-party plugin's skill.** The 12 core plugins that
   ship with claude-for-legal are off-limits to this command. If the named
   skill resolves to a path inside one of those plugins, refuse.
3. **Confirm before removing files.** Show the user every path that will be
   deleted. Proceed only on explicit `yes`.
4. **Log the uninstall.** Append an entry to `install-log.yaml` with action
   `uninstall` and a timestamp so the audit trail stays intact.
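
The four rules above can be sketched as one ordered sequence of checks. This is
a minimal sketch, not the `skill-manager` workflow itself. The function, the
exception, and every parameter name are hypothetical. It assumes Python 3.9+,
that the caller has already collected the recorded skill names and the core
plugin directories, that the skill lives in one real directory, and that
`install-log.yaml` ends in a newline. The log entry is the YAML list item that
`skill-manager` shows, with the keys `skill`, `action`, `timestamp`, and `path`.

```python
import json
import shutil
from datetime import datetime, timezone
from pathlib import Path
from typing import Callable, Iterable


class UninstallRefused(Exception):
    """Hypothetical error raised when a safety rule blocks the uninstall."""


def uninstall(
    name: str,
    skill_dir: Path,
    recorded: set[str],  # assumed: names from install-log.yaml and CLAUDE.md
    core_plugin_dirs: Iterable[Path],  # assumed: roots of the core plugins
    log_path: Path,
    ask: Callable[[str], str] = input,
) -> bool:
    """Hypothetical helper. Returns True if removed, False if the user declined."""
    # Rule 1: refuse any skill the hub did not record.
    if name not in recorded:
        raise UninstallRefused(f"{name} was not installed through this hub")

    # Rule 2: resolve symlinks and ".." before comparing, so an indirect path
    # into a core plugin is still caught.
    target = skill_dir.resolve()
    for core in core_plugin_dirs:
        if target.is_relative_to(core.resolve()):
            raise UninstallRefused(f"{name} is inside core plugin {core.name}")

    # Rule 3: print every path that will be deleted, then require "yes".
    for path in [target, *sorted(target.rglob("*"))]:
        print(path)
    if ask("Delete these paths? Type yes to proceed: ").strip() != "yes":
        return False
    shutil.rmtree(target)

    # Rule 4: append one list item with skill, action, timestamp, and path;
    # json.dumps produces double-quoted, escaped string values.
    stamp = datetime.now(timezone.utc).isoformat(timespec="seconds")
    with log_path.open("a", encoding="utf-8") as log:
        log.write(
            f"- skill: {json.dumps(name)}\n"
            "  action: uninstall\n"
            f"  timestamp: {json.dumps(stamp)}\n"
            f"  path: {json.dumps(str(target))}\n"
        )
    return True
```

In this sketch both refusals run before the user is prompted, so nobody is asked
to confirm a deletion that is not allowed. Any answer other than `yes` leaves
the files and the log untouched.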

If the user wants to stop a skill from running but keep its files (e.g., to
re-enable it later or to preserve its configuration), suggest
`/legal-builder-hub:disable` instead.

> Detailed uninstall, disable, and re-enable workflows live in the
> `skill-manager` reference skill — load it before doing substantive work.
